# Agent SDK Cheat Sheet

One page. Every shape you need. Keep this open while you build.

---

## Define a tool

```python
from claude_agent_sdk import tool

@tool(
    "tool_name",                      # name the model sees
    "When to use this tool...",       # description that guides the model's decision
    {"arg_name": str, "count": int},  # schema: Python types, auto-converted to JSON Schema
)
async def my_tool(args: dict) -> dict:
    value = args.get("arg_name", "")
    # ... do work ...
    return {"content": [{"type": "text", "text": "result here"}]}
```
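
A minimal sketch of a handler with real logic, left undecorated so you can call it without the SDK. `repeat_text` and its arguments are hypothetical, and the `is_error` key is an assumption to check against your SDK version.

```python
import asyncio

# Hypothetical handler for the schema {"text": str, "count": int}
async def repeat_text(args: dict) -> dict:
    text = args.get("text", "")
    count = args.get("count", 1)
    if count < 1:
        # Assumption: "is_error" marks the result as a failed call
        return {
            "content": [{"type": "text", "text": "count must be >= 1"}],
            "is_error": True,
        }
    return {"content": [{"type": "text", "text": " ".join([text] * count)}]}

result = asyncio.run(repeat_text({"text": "hi", "count": 2}))
print(result["content"][0]["text"])  # hi hi
```

To register it, apply the decorator as a function: `tool("repeat_text", "Repeat a string", {"text": str, "count": int})(repeat_text)`.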

## Bundle tools into an MCP server

```python
from claude_agent_sdk import create_sdk_mcp_server

my_server = create_sdk_mcp_server(
    name="myserver",
    version="1.0.0",
    tools=[my_tool, another_tool],
)
# Tool names become: mcp__<server_key>__<tool_name>
# where server_key is the dict key you use in mcp_servers={...}
```
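
One way to avoid typos in allowlists is to build the names from that pattern. A small sketch; `mcp_tool_name` is a hypothetical helper, not part of the SDK, and the `research` key is made up.

```python
def mcp_tool_name(server_key: str, tool_name: str) -> str:
    """Hypothetical helper: build mcp__<server_key>__<tool_name>."""
    return f"mcp__{server_key}__{tool_name}"

# Registered as mcp_servers={"myserver": my_server}
print(mcp_tool_name("myserver", "tool_name"))  # mcp__myserver__tool_name
# Same server under a hypothetical key: mcp_servers={"research": my_server}
print(mcp_tool_name("research", "tool_name"))  # mcp__research__tool_name
```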

## Define a sub-agent

```python
from claude_agent_sdk import AgentDefinition

researcher = AgentDefinition(
    description="When the orchestrator should delegate to me",
    prompt="You are a research analyst. Given a question, ...",
    tools=["mcp__myserver__tool_name"],  # this agent's allowlist
    model="haiku",                       # optional override
)
```

## Define a hook

```python
from claude_agent_sdk import HookMatcher
from claude_agent_sdk.types import HookContext, HookInput, HookJSONOutput

async def my_hook(
    input_data: HookInput, tool_use_id: str | None, context: HookContext
) -> HookJSONOutput:
    return {
        "hookSpecificOutput": {
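            "hookEventName": "UserPromptSubmit",  # the event you register it under
            "additionalContext": "Injected into the model's context",
        }
    }

# matcher=None applies no filter, so the hook runs every time the event fires
matcher = HookMatcher(matcher=None, hooks=[my_hook])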
```
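
A sketch of a hook that injects context only when it is relevant. `NOTES` and `inject_notes` are hypothetical, and plain dicts stand in for the SDK types. It assumes the prompt arrives as `input_data["prompt"]` and that returning `{}` changes nothing.

```python
import asyncio

# Hypothetical keyword -> note store
NOTES = {"deploy": "Deploys run from the release branch."}

async def inject_notes(input_data: dict, tool_use_id, context) -> dict:
    prompt = input_data.get("prompt", "").lower()  # assumed field name
    hits = [note for keyword, note in NOTES.items() if keyword in prompt]
    if not hits:
        return {}  # assumed no-op
    return {
        "hookSpecificOutput": {
            "hookEventName": "UserPromptSubmit",
            "additionalContext": "\n".join(hits),
        }
    }

out = asyncio.run(inject_notes({"prompt": "How do I deploy?"}, None, None))
print(out["hookSpecificOutput"]["additionalContext"])
```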

## Wire it all up

```python
from claude_agent_sdk import ClaudeSDKClient, ClaudeAgentOptions

options = ClaudeAgentOptions(
    model="claude-sonnet-4-6",
    system_prompt="You are ...",
    mcp_servers={"myserver": my_server},
    allowed_tools=["mcp__myserver__tool_name", "Task"],
    agents={"researcher": researcher},
    hooks={"UserPromptSubmit": [matcher]},
    permission_mode="bypassPermissions",
)

async with ClaudeSDKClient(options=options) as client:
    await client.query("Do the thing")
    async for message in client.receive_response():
        # handle AssistantMessage, UserMessage, ResultMessage
        ...
```
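
The options are linked by plain strings, so a quick pre-flight check can catch mismatches. A minimal sketch; `check_wiring` is a hypothetical helper that takes plain dicts and lists rather than SDK objects.

```python
def check_wiring(server_tools: dict, allowed_tools: list, agent_tools: dict) -> list:
    """Hypothetical check: return a list of wiring problems (empty means none found)."""
    known = {
        f"mcp__{key}__{name}" for key, names in server_tools.items() for name in names
    }
    problems = []
    if agent_tools and "Task" not in allowed_tools:
        problems.append("agents defined but Task is not allowed")
    for owner, names in [("main", allowed_tools), *agent_tools.items()]:
        for name in names:
            # Built-in tools such as Task have no mcp__ prefix, so they are skipped
            if name.startswith("mcp__") and name not in known:
                problems.append(f"{owner}: unknown tool {name}")
    return problems

problems = check_wiring(
    server_tools={"myserver": ["tool_name"]},
    allowed_tools=["mcp__myserver__tool_name", "Task"],
    agent_tools={"researcher": ["mcp__my_server__tool_name"]},  # deliberate typo
)
print(problems)  # ['researcher: unknown tool mcp__my_server__tool_name']
```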

---

## Hook events

| Event | Fires when | Common use |
|---|---|---|
| `UserPromptSubmit` | A user message is about to go to the model | Inject context, write audit logs |
| `PreToolUse` | A tool is about to run | Block dangerous operations, validate inputs |
| `PostToolUse` | A tool has returned | Transform results, trigger side effects |
| `Stop` | The agent finishes its turn | Clean up, record metrics |
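
A sketch of the blocking use of `PreToolUse`. `BLOCKED` and `block_dangerous` are hypothetical. The `Bash` tool name, the input fields (`tool_name`, `tool_input`, `command`), and the output keys (`permissionDecision`, `permissionDecisionReason`) are assumptions to verify against your SDK version.

```python
import asyncio

BLOCKED = ("rm -rf", "git push --force")  # hypothetical deny list

async def block_dangerous(input_data: dict, tool_use_id, context) -> dict:
    if input_data.get("tool_name") != "Bash":  # assumed field and tool name
        return {}
    command = input_data.get("tool_input", {}).get("command", "")
    for pattern in BLOCKED:
        if pattern in command:
            return {
                "hookSpecificOutput": {
                    "hookEventName": "PreToolUse",
                    "permissionDecision": "deny",  # assumed output keys
                    "permissionDecisionReason": f"Blocked pattern: {pattern}",
                }
            }
    return {}  # no decision: normal permission handling continues

event = {"tool_name": "Bash", "tool_input": {"command": "rm -rf build"}}
decision = asyncio.run(block_dangerous(event, None, None))
print(decision["hookSpecificOutput"]["permissionDecision"])  # deny
```

Register it with `hooks={"PreToolUse": [HookMatcher(matcher="Bash", hooks=[block_dangerous])]}`. Substring matching is easy to evade, so treat it as a guardrail rather than a sandbox.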

---

## See it in this repo

| Pattern | File |
|---|---|
| Tool definition | `01-guided-demo/tools.py` · `02-breakouts/_shared/tool_library.py` |
| Sub-agent definition | `01-guided-demo/subagents.py` · `02-breakouts/_shared/subagent_library.py` |
| Hook definition | `01-guided-demo/memory.py` |
| Options assembly | `01-guided-demo/agent.py:build_options()` (**read this one first**) |
| Message rendering | `01-guided-demo/agent.py:render_message()` |

---

## Key distinctions

**Main agent vs. sub-agent:** The main agent is the one *you* talk to via `client.query()`. Sub-agents are *its* workers: it spawns them via the `Task` tool, and each runs in its own isolated context.
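
A toy model of that isolation, not SDK internals. `spawn_subagent` is a hypothetical stand-in for `Task`, and it assumes only the sub-agent's final answer flows back to the main agent.

```python
def spawn_subagent(prompt: str, task: str) -> tuple:
    """Hypothetical stand-in for the Task tool."""
    context = [prompt, task]           # fresh context: no main-agent history
    context.append("raw tool output")  # intermediate work stays in here
    return context, f"summary of: {task}"

main_context = ["user: Do the thing"]
sub_context, summary = spawn_subagent("You are a research analyst.", "find sources")
main_context.append(summary)  # assumption: only the final answer comes back
print(main_context)  # ['user: Do the thing', 'summary of: find sources']
```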

**Tool vs. hook:** The *model* calls tools, mid-turn. The *SDK* calls hooks, on lifecycle events. The model knows about tools; it never sees or calls a hook, only the hook's effects (such as injected `additionalContext`).
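
A toy dispatch function showing who calls what, not the SDK's implementation. All names (`dispatch`, `echo`, `no_secrets`) are hypothetical, and each hook is simplified to return a denial reason or `None`.

```python
def dispatch(name: str, args: dict, tools: dict, pre_hooks: list) -> str:
    """Hypothetical SDK-side handling of one tool call the model requested."""
    for hook in pre_hooks:         # the SDK runs hooks; the model never asks for them
        reason = hook(name, args)
        if reason:
            return f"denied: {reason}"
    return tools[name](args)       # the model chose this tool by name

def no_secrets(name: str, args: dict):
    """Hypothetical pre-tool hook: return a reason to deny, else None."""
    return "secret in input" if "secret" in args["text"] else None

tools = {"echo": lambda args: args["text"]}
visible_to_model = list(tools)     # tool names only, no hooks

print(visible_to_model)                                             # ['echo']
print(dispatch("echo", {"text": "hi"}, tools, [no_secrets]))        # hi
print(dispatch("echo", {"text": "a secret"}, tools, [no_secrets]))  # denied: secret in input
```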
