# FAQ

Common questions about the SDK and this workshop.

---

### How is the Agent SDK different from just using the Messages API directly?

You *can* build everything in this workshop with the raw Messages API. The SDK gives you:

- **The agentic loop for free.** You don't write the `while stop_reason == "tool_use"` loop. You subscribe to a message stream.
- **Simpler tool definition.** You use the `@tool` decorator with Python types instead of hand-written JSON Schema.
- **Sub-agents as a primitive.** The `Task` tool and `AgentDefinition` pattern don't exist in the raw API, so you'd have to build your own.
- **Lifecycle hooks.** `PreToolUse`, `PostToolUse`, and `UserPromptSubmit` fire automatically, with no manual interception.
- **Session management, retries, and streaming** out of the box.

Expect roughly 50% fewer lines of code for equivalent behavior. See [`docs/CHEATSHEET.md`](./CHEATSHEET.md) for the full pattern reference.
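
To make "the agentic loop for free" concrete, here is a minimal sketch of the loop you'd write yourself against the Messages API. It uses plain dicts in place of the API client's response objects, and `run_agent_loop`, `fake_create_message`, and the `add` tool are hypothetical names so the example runs offline.

```python
from typing import Any, Callable


def run_agent_loop(
    create_message: Callable[[list], dict],
    tools: dict[str, Callable[..., Any]],
    prompt: str,
) -> str:
    """Hypothetical helper: call the model until it stops requesting tools."""
    messages = [{"role": "user", "content": prompt}]
    response = create_message(messages)
    while response["stop_reason"] == "tool_use":
        # Echo the assistant turn back, then answer each tool_use block by id.
        messages.append({"role": "assistant", "content": response["content"]})
        results = [
            {
                "type": "tool_result",
                "tool_use_id": block["id"],
                "content": str(tools[block["name"]](**block["input"])),
            }
            for block in response["content"]
            if block["type"] == "tool_use"
        ]
        messages.append({"role": "user", "content": results})
        response = create_message(messages)
    return "".join(b["text"] for b in response["content"] if b["type"] == "text")


def fake_create_message(messages: list) -> dict:
    """Hypothetical stand-in for the API: one tool call, then a final answer."""
    if len(messages) == 1:
        call = {"type": "tool_use", "id": "t1", "name": "add", "input": {"a": 2, "b": 3}}
        return {"stop_reason": "tool_use", "content": [call]}
    result = messages[-1]["content"][0]["content"]
    text = {"type": "text", "text": f"The sum is {result}."}
    return {"stop_reason": "end_turn", "content": [text]}


answer = run_agent_loop(fake_create_message, {"add": lambda a, b: a + b}, "What is 2 + 3?")
print(answer)  # The sum is 5.
```

This sketch leaves out error handling, retries, and streaming, all of which a hand-rolled version would also need.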

---

### What's the difference between an agent and a sub-agent?

| | Main agent | Sub-agent |
|---|---|---|
| Who defines it | You, via `ClaudeAgentOptions` | You, via `AgentDefinition` |
| Who invokes it | You, via `client.query()` | The main agent, via `Task(subagent_type="...", prompt="...")` |
| Context window | The one you're watching | Its own, isolated |
| Sees conversation history? | Yes | No, only the prompt passed to `Task` |

The main agent is the one you talk to. Sub-agents are its workers: each one is spun up on demand, runs to completion, returns one answer, and is discarded.
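
A toy model of that isolation, not SDK code: `ToyAgent` and `run_task` are hypothetical names, and the "answer" only reports how many messages the worker could see.

```python
from dataclasses import dataclass, field


@dataclass
class ToyAgent:
    """Hypothetical stand-in for an agent and its context window."""
    system_prompt: str
    history: list[str] = field(default_factory=list)


def run_task(system_prompt: str, prompt: str) -> str:
    """Hypothetical stand-in for a Task call: fresh context in, one string out."""
    worker = ToyAgent(system_prompt)  # starts with an empty history
    worker.history.append(prompt)     # the only conversation message it receives
    return f"answer based on {len(worker.history)} message(s)"


main_agent = ToyAgent("You are the orchestrator.")
main_agent.history += ["My budget is $500.", "Find me a laptop."]

# The budget has to be restated, because the worker never saw the first message.
reply = run_task("You research products.", "Find laptops under $500.")
main_agent.history.append(reply)  # only the final answer comes back
print(reply)  # answer based on 1 message(s)
```

The practical consequence: anything a sub-agent needs from the conversation has to be written into the `Task` prompt.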

---

### What's the difference between a tool and a hook?

| | Tool | Hook |
|---|---|---|
| Who triggers it | The model, mid-turn | The SDK, on lifecycle events |
| Model aware of it? | Yes, it's in the tool list | No, it sees only the effects (injected context, a blocked call) |
| Use for | Capabilities the agent needs | Guardrails, context injection, logging, blocking |

A tool is something the model *chooses* to call. A hook is a callback that fires *automatically* when something happens (user submits a prompt, tool is about to run, etc.).

The memory system in Stage 3 uses both: a **tool** lets the model choose what to save, and a **hook** automatically injects saved memories into every new conversation.
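
A minimal sketch of that pairing, not the Stage 3 code itself. `save_memory`, `inject_memories`, the `note` argument, and the in-process `MEMORIES` list are hypothetical. The callback signatures and return dicts are assumed to match the SDK's tool and hook conventions, so check them against your installed version.

```python
import asyncio
from typing import Any, Optional

MEMORIES: list[str] = []  # hypothetical store; lost when the process exits


async def save_memory(args: dict[str, Any]) -> dict[str, Any]:
    """Hypothetical tool handler: runs only when the model decides to call it."""
    MEMORIES.append(args["note"])
    return {"content": [{"type": "text", "text": "Saved."}]}


async def inject_memories(
    input_data: dict[str, Any], tool_use_id: Optional[str], context: Any
) -> dict[str, Any]:
    """Hypothetical hook callback: runs whenever its event fires."""
    if not MEMORIES:
        return {}  # nothing to inject
    notes = "\n".join(f"- {note}" for note in MEMORIES)
    # Assumed output shape for adding context from a UserPromptSubmit hook.
    return {
        "hookSpecificOutput": {
            "hookEventName": "UserPromptSubmit",
            "additionalContext": f"Saved memories:\n{notes}",
        }
    }


# Call both directly to show the flow; in a real agent the SDK invokes them.
asyncio.run(save_memory({"note": "Prefers short answers"}))
hook_output = asyncio.run(inject_memories({}, None, None))
print(hook_output["hookSpecificOutput"]["additionalContext"])
```

In a real agent you'd wrap `save_memory` with `@tool` and register `inject_memories` for `UserPromptSubmit`. That event fires on every prompt, so add a guard if you only want to inject once per conversation.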

---

### Why are all the tools fake / mock data?

Two reasons:

1. **The workshop is about SDK patterns, not integrations.** If we used real APIs, half the session would be "get your Salesforce/Jira/whatever credentials working." Mock data lets you focus on the interesting part.
2. **Reliability.** Real APIs flake, rate-limit, and change. A workshop that depends on third-party uptime is a workshop waiting to go sideways.

The `@tool` contract is the same either way. In production you'd swap the mock implementation for a real API call, and the agent code wouldn't change.
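
One way to keep that swap small is to pass the data source into the handler. This is a sketch under assumptions: `make_ticket_tool`, `mock_lookup`, and the ticket data are hypothetical, and the return dict is assumed to follow the SDK's tool-result shape.

```python
import asyncio
from typing import Any, Awaitable, Callable

MOCK_TICKETS = {"T-1": "open", "T-2": "closed"}  # hypothetical mock data


async def mock_lookup(ticket_id: str) -> str:
    """Hypothetical mock backend; a real one would call your ticketing API."""
    return MOCK_TICKETS.get(ticket_id, "not found")


def make_ticket_tool(lookup: Callable[[str], Awaitable[str]]):
    """Build a handler whose input and output shape don't depend on the backend."""

    async def get_ticket_status(args: dict[str, Any]) -> dict[str, Any]:
        status = await lookup(args["ticket_id"])
        text = f"{args['ticket_id']}: {status}"
        return {"content": [{"type": "text", "text": text}]}

    return get_ticket_status


handler = make_ticket_tool(mock_lookup)  # swap the argument to go to production
result = asyncio.run(handler({"ticket_id": "T-1"}))
print(result["content"][0]["text"])  # T-1: open
```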

---

### Can I use a different model?

Yes. Change `MODEL` in `config.py` to any model ID your API key has access to:

- `claude-sonnet-4-6`: the default, fast and cheap
- `claude-opus-4-6`: slower and pricier, but the highest quality
- `claude-haiku-4-5`: the fastest, a good fit for sub-agents

Sub-agents can also use a different model from the main agent (the starter sub-agent configs all use `"haiku"`).
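
A minimal config sketch of that split, assuming the `claude_agent_sdk` package is installed. The description and prompt given to the `researcher` agent here are sample text.

```python
from claude_agent_sdk import AgentDefinition, ClaudeAgentOptions

MODEL = "claude-opus-4-6"  # in the workshop, this value lives in config.py

options = ClaudeAgentOptions(
    model=MODEL,              # model for the main agent
    allowed_tools=["Task"],   # lets the main agent spawn sub-agents
    agents={
        # Sub-agent running on a faster model than the main agent.
        "researcher": AgentDefinition(
            description="Researches a single topic and returns a summary.",
            prompt="You research one topic and reply with a short summary.",
            model="haiku",
        ),
    },
)
```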

---

### How much does a workshop session cost?

Roughly: the four-stage guided demo at default settings runs **under $0.10** for sonnet, maybe **$0.30–0.50** for opus. The SDK prints the cost after each turn (`[done — 3 turn(s), $0.0234]`).

Breakout cost depends on how often you rerun your agent. Budget a dollar or two for an active session.
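
As a back-of-the-envelope check, this sketch counts how many runs of the whole guided demo fit in a two-dollar budget at the upper estimates above. `runs_within_budget` is a hypothetical helper.

```python
def runs_within_budget(budget_cents: int, cost_per_run_cents: int) -> int:
    """Hypothetical helper: whole runs that fit in a budget (cents avoid float rounding)."""
    return budget_cents // cost_per_run_cents


# One guided demo run at the upper estimate ($0.10 Sonnet, $0.50 Opus).
sonnet_runs = runs_within_budget(200, 10)
opus_runs = runs_within_budget(200, 50)
print(sonnet_runs, opus_runs)  # 20 4
```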

---

### Can I run sub-agents in parallel?

Yes, but it's **prompt-driven, not code-driven.** The model spawns sub-agents by calling the `Task` tool. If the model emits multiple `Task` calls in a single turn, the SDK runs them in parallel.

To get parallelism, ask for it explicitly in the orchestrator's system prompt: *"When researching multiple topics, spawn a separate researcher for each in the same turn. Don't wait for one to finish before starting the next."*
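
This toy simulation shows why the grouping of `Task` calls matters. It is not the SDK's scheduler: it assumes calls within one turn run concurrently (modeled with `asyncio.gather`) while turns run one after another. `fake_subagent` and `peak_concurrency` are hypothetical names.

```python
import asyncio


async def fake_subagent(topic: str, stats: dict[str, int]) -> str:
    """Hypothetical worker that records how many workers are active at once."""
    stats["active"] += 1
    stats["peak"] = max(stats["peak"], stats["active"])
    await asyncio.sleep(0.01)  # stands in for the sub-agent's work
    stats["active"] -= 1
    return f"notes on {topic}"


async def peak_concurrency(turns: list[list[str]]) -> int:
    """Each inner list holds the Task calls emitted in one model turn."""
    stats = {"active": 0, "peak": 0}
    for task_calls in turns:
        # Assumption: a turn's calls start together and the next turn waits for all of them.
        await asyncio.gather(*(fake_subagent(topic, stats) for topic in task_calls))
    return stats["peak"]


one_turn = asyncio.run(peak_concurrency([["a", "b", "c"]]))
three_turns = asyncio.run(peak_concurrency([["a"], ["b"], ["c"]]))
print(one_turn, three_turns)  # 3 1
```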

---

### Why doesn't `ENABLE_MEMORY` give the agent memory of the current conversation?

The agent already remembers the current conversation. That just isn't what `ENABLE_MEMORY` unlocks.

**Within-session memory** (ask a follow-up, it remembers the context) works at **every stage** because `ClaudeSDKClient` preserves conversation history while connected. You get this for free with no toggle.

**Cross-session memory** (close the terminal, run again tomorrow, it still knows your preferences) is what Stage 3 adds. That's the part that needs a persistence layer.
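
A persistence layer can be as small as a JSON file. This is a minimal sketch, not the Stage 3 implementation: `MemoryStore` and the `memories.json` file name are hypothetical, and it assumes a single process writes to the file.

```python
import json
import tempfile
from pathlib import Path


class MemoryStore:
    """Hypothetical file-backed store that survives process restarts."""

    def __init__(self, path: Path) -> None:
        self.path = path

    def load(self) -> list[str]:
        # A missing file means nothing has been saved yet.
        if not self.path.exists():
            return []
        return json.loads(self.path.read_text(encoding="utf-8"))

    def save(self, note: str) -> None:
        # Read-modify-write; assumes no concurrent writers.
        notes = self.load() + [note]
        self.path.write_text(json.dumps(notes), encoding="utf-8")


with tempfile.TemporaryDirectory() as tmp:
    path = Path(tmp) / "memories.json"  # hypothetical file name
    MemoryStore(path).save("Prefers metric units")  # today's session
    recalled = MemoryStore(path).load()             # a new instance, like tomorrow's run

print(recalled)  # ['Prefers metric units']
```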

---

### How do I evaluate whether my agent is actually good?

This was the biggest gap folks flagged in the last workshop. The short answer for now:

1. **Write down 5–10 test prompts** that cover what the agent should handle
2. **Run them after each config change** and score pass/fail manually
3. **Look for regressions**, such as a prompt that got worse after you enabled a sub-agent

The SDK doesn't have a built-in eval harness yet. For production agents, most teams build a simple one: keep a list of (prompt, expected_behavior) pairs, run each prompt through the agent, and have a model judge the outputs. We're working on better guidance here.
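
A minimal sketch of such a harness. All names and test cases are hypothetical, the agents are stubs, and a plain keyword match is swapped in for the model judge so the example runs offline.

```python
from dataclasses import dataclass
from typing import Callable


@dataclass(frozen=True)
class Case:
    prompt: str
    expected_behavior: str


def keyword_judge(output: str, expected: str) -> bool:
    """Hypothetical stand-in for a model judge: case-insensitive substring match."""
    return expected.lower() in output.lower()


def evaluate(
    agent: Callable[[str], str],
    judge: Callable[[str, str], bool],
    cases: list[Case],
) -> dict[str, bool]:
    """Run every case and map each prompt to pass (True) or fail (False)."""
    return {c.prompt: judge(agent(c.prompt), c.expected_behavior) for c in cases}


def regressions(before: dict[str, bool], after: dict[str, bool]) -> list[str]:
    """Return prompts that passed before a config change and fail after it."""
    return [p for p, passed in before.items() if passed and not after[p]]


CASES = [Case("Capital of France?", "Paris"), Case("What is 2 + 2?", "4")]

# Stub agents standing in for two configs of the same agent.
before = evaluate(lambda p: "Paris" if "France" in p else "4", keyword_judge, CASES)
after = evaluate(lambda p: "Paris", keyword_judge, CASES)
print(regressions(before, after))  # ['What is 2 + 2?']
```

Passing the judge in as an argument lets you start with cheap string checks and move to a model judge later without touching the cases.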

---

### Can I run this with Claude Code instead of the SDK directly?

Not for this workshop, since the exercises are specifically about the SDK's Python API. That said, the Agent SDK and Claude Code share the same underlying primitives (tools, sub-agents, hooks), so the mental models transfer directly.

---

### I want to build something for real after this. Where do I start?

1. The [SDK README](https://github.com/anthropics/claude-agent-sdk-python) and its `examples/` directory
2. The [cookbook agents](https://github.com/anthropics/claude-cookbooks/tree/main/claude_agent_sdk), which are production-shaped reference implementations
3. The breakout you worked on here: swap the mock tools for real integrations and you have a working agent
