# Troubleshooting

Common things that go wrong and how to fix them. Run `./workshop check` first, since it catches most of these automatically.

---

## "ANTHROPIC_API_KEY is not set"

The agent can't find your key. In order of likelihood:

1. **You didn't create `.env`:** run `cp .env.example .env` and add your key to the new file.
2. **You edited `.env.example` instead of `.env`:** the example file is just a template.
3. **`.env` is in the wrong directory:** it loads from the repo root, so if you moved it, the agents won't find it.
4. **Your key has stray whitespace or quotes:** make sure the line is exactly `ANTHROPIC_API_KEY=sk-ant-...` with no quotes or trailing spaces.

To verify: run `./workshop check`.
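
If you want to see which formatting rule your file breaks, here is a minimal sketch you can run from the repo root. It assumes `.env` holds plain `KEY=value` lines. `check_env_text` is a hypothetical helper, not part of the workshop code, and it may be stricter than the loader the workshop actually uses.

```python
from pathlib import Path

KEY = "ANTHROPIC_API_KEY"


def check_env_text(text: str) -> list[str]:
    """Hypothetical helper: list formatting problems on the API key line."""
    # Assumption: .env uses plain KEY=value lines, one per line.
    for line in text.splitlines():
        name, sep, value = line.partition("=")
        if not sep or name.strip() != KEY:
            continue  # not the key line
        problems = []
        if name != KEY or value != value.strip():
            problems.append("stray whitespace on the key line")
        if value.strip()[:1] in ("'", '"'):
            problems.append("value is quoted")
        if not value.strip(" \t'\"").startswith("sk-ant-"):
            problems.append("value does not start with sk-ant-")
        return problems
    return [f"{KEY} line not found"]


if __name__ == "__main__":
    env_file = Path(".env")
    if env_file.is_file():
        print(check_env_text(env_file.read_text()) or "key line looks fine")
    else:
        print("No .env in", Path.cwd())
```

It reports problems without ever printing the key, so the output is safe to share when asking for help.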

---

## "No module named 'claude_agent_sdk'"

You didn't install the requirements, or you installed them into a different Python environment than the one you're running.

```bash
# Make sure you're using the same python/pip
which python
which pip

# Reinstall
pip install -r requirements.txt
```

If you use `pyenv`, `conda`, or a virtualenv, double-check you're inside the right environment.
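
You can also ask Python itself which interpreter is running and whether it can see the package. This is a small sketch, assuming you run it with the same `python` command you use for the agent. `is_importable` is a hypothetical helper name.

```python
import importlib.util
import sys


def is_importable(name: str) -> bool:
    """Hypothetical helper: True if this interpreter can find a top-level module."""
    return importlib.util.find_spec(name) is not None


if __name__ == "__main__":
    print("interpreter:", sys.executable)
    # The prefixes differ inside a venv (conda environments are not detected this way).
    print("in a venv:", sys.prefix != sys.base_prefix)
    if is_importable("claude_agent_sdk"):
        print("claude_agent_sdk is installed for this interpreter")
    else:
        # Using this interpreter's own path targets the right environment.
        print(f'fix: "{sys.executable}" -m pip install -r requirements.txt')
```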

---

## "SyntaxError" when running agent.py

You're probably on **Python 3.9 or older**. The SDK uses `X | Y` union syntax which needs 3.10+.

Check: `python --version`

If you have multiple Python versions installed, try `python3.10`, `python3.11`, etc. explicitly.
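
To test a given interpreter against the 3.10 minimum, a sketch like this works on old versions too, because it avoids 3.10-only syntax. `version_error` is a hypothetical helper, not something the workshop ships.

```python
import sys

MINIMUM = (3, 10)


def version_error(version=sys.version_info):
    """Hypothetical helper: return a message if `version` is too old, else None."""
    found = tuple(version[:2])  # (major, minor)
    if found >= MINIMUM:
        return None
    return "Python {}.{}+ required, found {}.{}".format(*(MINIMUM + found))


if __name__ == "__main__":
    print(version_error() or "Python version OK")
```

Comparing tuples rather than strings matters here: as strings, `"3.10"` sorts before `"3.9"`.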

---

## The agent hangs / is very slow

A few possibilities:

- **Normal on the first run:** the first request to the API takes a few seconds to warm up. Subsequent requests are faster.
- **Stage 2 with sub-agents:** each sub-agent spawn is its own API round-trip, so two sub-agents can easily add 5–10 seconds. This is expected.
- **You have a typo in a tool name:** if an entry in `allowed_tools` doesn't match the actual tool name (wrong server prefix, spelling error), the agent may loop trying to call it. Check the console for repeated failed tool calls.
- **Network issue:** try a plain `curl https://api.anthropic.com/` to rule this out. Any HTTP response, even an error status, means you can reach the API host.
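
For the typo case, one way to spot the bad entry is to compare `allowed_tools` against the names you actually registered. This is a minimal sketch using the standard library's `difflib`. The `find_typos` helper is hypothetical and both tool names come from the guided demo, so paste in your own lists.

```python
import difflib


def find_typos(allowed, registered):
    """Hypothetical helper: map each unknown MCP tool name to its closest match."""
    typos = {}
    for name in allowed:
        # Only MCP tools are checked; other entries are left alone.
        if name.startswith("mcp__") and name not in registered:
            matches = difflib.get_close_matches(name, registered, n=1)
            typos[name] = matches[0] if matches else None
    return typos


# Tool names from the guided demo, with one deliberate typo.
registered = ["mcp__research__search_company_news", "mcp__research__get_company_financials"]
allowed_tools = ["mcp__research__serch_company_news", "mcp__research__get_company_financials"]

print(find_typos(allowed_tools, registered))
# {'mcp__research__serch_company_news': 'mcp__research__search_company_news'}
```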

---

## "Error: Tool 'mcp__X__Y' not found"

The model is trying to call a tool that wasn't registered. This usually means the server prefix of a tool name in `allowed_tools` doesn't match the MCP server key.

The naming pattern is `mcp__{server_key}__{tool_name}`, where `server_key` is the dict key you used in `mcp_servers={...}`, not the server's internal name.

For the guided demo: the server key is `"research"` (set in `agent.py:build_options()`), so tools are `mcp__research__*`. For breakouts: the server key matches the category name (`"support"` → `mcp__support__*`).
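
A minimal sketch of the pattern, assuming plain dicts as stand-ins for the real server objects. The `mcp_tool_name` helper and the `internal_name` and `tools` fields are hypothetical. The `"research"` and `"support"` keys and the tool names come from the workshop.

```python
def mcp_tool_name(server_key: str, tool_name: str) -> str:
    """Hypothetical helper: build a name following mcp__{server_key}__{tool_name}."""
    return f"mcp__{server_key}__{tool_name}"


# Stand-in dicts (not SDK objects); the field names are made up.
mcp_servers = {
    "research": {"internal_name": "research-tools", "tools": ["search_company_news"]},
    "support": {"internal_name": "support-tools", "tools": ["lookup_customer"]},
}

# The prefix comes from the dict key; internal_name is never used.
allowed_tools = [
    mcp_tool_name(key, tool)
    for key, server in mcp_servers.items()
    for tool in server["tools"]
]

print(allowed_tools)
# ['mcp__research__search_company_news', 'mcp__support__lookup_customer']
```

Deriving the list from the dict keys means that renaming a key can't leave a stale prefix behind.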

---

## "memory_store.json: Permission denied"

The memory system writes to a file in the same directory as the code. If you cloned into a read-only location, that write fails.

Quick fix: run `chmod -R u+w .` in the repo root. This only helps if you own the files; otherwise, re-clone into a directory you can write to.
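
To confirm the fix worked without starting the agent, you can attempt a harmless write. This sketch assumes you run it from the directory where `memory_store.json` lives. `can_write` is a hypothetical helper.

```python
import tempfile
from pathlib import Path


def can_write(path: Path) -> bool:
    """Hypothetical helper: True if `path` can be written or created."""
    try:
        if path.exists():
            # Append mode needs write permission but leaves the contents intact.
            with path.open("a"):
                pass
        else:
            # No file yet: check that its directory accepts new files.
            with tempfile.TemporaryFile(dir=str(path.parent)):
                pass
    except OSError:
        return False
    return True


if __name__ == "__main__":
    # Assumption: the current directory is the one holding the memory file.
    print("writable:", can_write(Path("memory_store.json")))
```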

---

## "No news found for 'Apple'" / "No customer data available"

The mock tools only know about the **fictional** companies/customers/services in the data files. They don't know real companies.

- Guided demo companies: Tinplate Merchant Systems, Bucklefern Commerce Holdings, Ironvane Freight Systems
- Each breakout has its own data — check `data/*.json` for what's available

The error messages list what *is* known, so the agent will usually self-correct.
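
If you write your own mock tool, the same idea might look like this sketch. The `search_news` name, the placeholder headlines, and the exact message wording are assumptions. Only the company names come from the guided demo.

```python
# Placeholder headlines; the workshop's real data lives in its data files.
NEWS = {
    "Tinplate Merchant Systems": ["placeholder headline"],
    "Bucklefern Commerce Holdings": ["placeholder headline"],
    "Ironvane Freight Systems": ["placeholder headline"],
}


def search_news(company: str) -> str:
    """Hypothetical mock tool: return headlines, or an error listing valid names."""
    if company not in NEWS:
        known = ", ".join(NEWS)
        # Naming the valid options gives the model something to retry with.
        return f"No news found for '{company}'. Known companies: {known}"
    return "\n".join(NEWS[company])


print(search_news("Apple"))
```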

---

## Colors look like garbage (`\033[96m` literals in output)

Your terminal doesn't support ANSI colors, or you're redirecting output to a file or pipe.

Set `NO_COLOR=1` before running:

```bash
NO_COLOR=1 ./workshop demo
```
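
If you add colored output of your own, here is a sketch of one common way to honor `NO_COLOR`. The `colorize` helper is hypothetical, and the extra `isatty()` check is an addition that the workshop's code may not make.

```python
import os
import sys

BRIGHT_CYAN = "\033[96m"
RESET = "\033[0m"


def colorize(text, stream=None, env=None):
    """Hypothetical helper: add color codes only when they are likely to render."""
    stream = sys.stdout if stream is None else stream
    env = os.environ if env is None else env
    # Skip color if NO_COLOR is non-empty or output goes to a file or pipe.
    if env.get("NO_COLOR") or not stream.isatty():
        return text
    return f"{BRIGHT_CYAN}{text}{RESET}"


print(colorize("hello"))
```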

---

## The agent isn't using its tools / sub-agents

Even with tools enabled, the model *decides* whether to use them. A few reasons it might not:

- **Your prompt doesn't require them:** "say hi" doesn't need tools. Ask something that requires looking things up.
- **The system prompt doesn't encourage tool use:** the starter prompts nudge toward tools. If you rewrote the prompt, you may have dropped that nudge.
- **Sub-agents specifically:** the model needs to be told to delegate. The shared runner automatically appends a "you can delegate to these sub-agents" suffix, but if you overrode the system prompt assembly, that suffix might be missing.

Try being explicit in your request: "Use your research tools to find..." or "Delegate the research to the researcher sub-agent."
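
If you assemble the system prompt yourself, you can add the delegation hint back along these lines. This is a rough sketch, not the shared runner's code: `build_system_prompt`, the base prompt, and the exact suffix wording are assumptions.

```python
def build_system_prompt(base: str, subagents: list[str]) -> str:
    """Hypothetical helper: append a delegation hint when sub-agents exist."""
    if not subagents:
        return base  # nothing to delegate to, so no suffix
    names = ", ".join(subagents)
    # Assumed wording; the shared runner's real suffix may differ.
    return f"{base}\n\nYou can delegate to these sub-agents: {names}."


# Example base prompt that also nudges the model toward its tools.
prompt = build_system_prompt(
    "Use your research tools to look things up before answering.",
    ["researcher"],
)
print(prompt)
```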

---

## I changed config.py but nothing changed

You have to **restart the agent** after each config change. The config is loaded once at startup and isn't hot-reloaded.

Press Ctrl-C to exit, then re-run `./workshop demo`.
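
In ordinary Python, an imported module runs once per process and is then cached in `sys.modules`. The sketch shows the effect with a throwaway file. `demo_config` is a hypothetical name.

```python
import importlib
import sys
import tempfile
from pathlib import Path

with tempfile.TemporaryDirectory() as tmp:
    # Hypothetical config module, created just for this demo.
    config_file = Path(tmp) / "demo_config.py"
    config_file.write_text("MAX_TURNS = 5\n")
    sys.path.insert(0, tmp)

    before_edit = importlib.import_module("demo_config").MAX_TURNS

    # Edit the file on disk while the process is still running.
    config_file.write_text("MAX_TURNS = 10\n")

    # The second import returns the cached module, so the edit is not seen.
    after_edit = importlib.import_module("demo_config").MAX_TURNS
    sys.path.remove(tmp)

print(before_edit, after_edit)  # 5 5
```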

---

## Everything works but the output quality is bad

This is the fun part: welcome to prompt engineering. See the "What to tinker with" section in each breakout's README for specific suggestions.

General advice: be more specific in the system prompt. "Be helpful" is too vague. "When given a ticket, first look up the customer, then search the KB, then draft a response" is actionable.
